# Changelog

## [1.2.2](https://github.com/anthropics/anthropic-sdk-csharp/compare/Bedrock-v1.2.1...Bedrock-v1.2.2) (2026-12-21)

### Chores

* **internal:** share the AWS sign-in code between the AWS and Bedrock Mantle clients

## [1.2.1](https://github.com/anthropics/anthropic-sdk-csharp/compare/Bedrock-v1.2.0...Bedrock-v1.2.1) (2026-12-18)

### Chores

* **internal:** refuse unknown message endpoints on cloud platform clients

## [1.2.0](https://github.com/anthropics/anthropic-sdk-csharp/compare/Bedrock-v1.1.4...Bedrock-v1.2.0) (2026-12-16)

### Features

* **bedrock:** support token counting on the Bedrock client


### Chores

* **internal:** generate the clients for other platforms

## [1.1.4](https://github.com/anthropics/anthropic-sdk-csharp/compare/Bedrock-v1.1.3...Bedrock-v1.1.4) (2026-12-14)

### Bug Fixes

* **bedrock:** make signed GET requests from `AnthropicBedrockMantleClient` work on .NET Framework

## [1.1.3](https://github.com/anthropics/anthropic-sdk-csharp/compare/Bedrock-v1.1.2...Bedrock-v1.1.3) (2026-12-10)

### Bug Fixes

* **bedrock:** read keys from a custom AWS credentials provider once in `FromEnv()`

  As it did in 1.1.1, `AnthropicBedrockCredentialsHelper.FromEnv()` reads the keys only once when they come from an `AWSCredentials` class that is not part of `AWSSDK.Core` (including classes from other AWS packages), or from a role assumed with such a class. Requests are signed with the keys read by that call, so call `FromEnv()` again after they expire. Keys from SSO, a container or instance role, `credential_process` or a role in a profile are still renewed.

* **deps:** require System.Text.Json 10.0.16

  This version fixes CVE-2026-128145. An app that pins System.Text.Json, System.Text.Encodings.Web or System.IO.Pipelines below 10.0.16 gets build error NU1605 until it raises the pin. On .NET Framework, this also applies to Microsoft.Bcl.AsyncInterfaces.

## [1.1.2](https://github.com/anthropics/anthropic-sdk-csharp/compare/Bedrock-v1.1.1...Bedrock-v1.1.2) (2026-12-09)

### Bug Fixes

* **bedrock:** renew temporary AWS credentials from `FromEnv()`

  `AnthropicBedrockCredentialsHelper.FromEnv()` previously read the credentials once, so requests failed with a 403 error after temporary credentials expired. Credentials from SSO, a container or instance role, `credential_process` or an assumed role (which needs the `AWSSDK.SecurityToken` package) are now renewed. If a renewal fails, the request throws `AnthropicException`. Time spent waiting for a renewal counts toward the client's timeout. Keys stored in environment variables or in a profile file are still read once.

  `FromEnv()` now returns an `AnthropicBedrockPrivateKeyCredentials` only for those stored keys. A cast to that type fails for other sources, including App.config on .NET Framework.
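
The difference between reading keys once and renewing them can be sketched as follows. This is a language-neutral illustration in Python, not the SDK's code: every name here is hypothetical, and the one-hour lifetime is sample data.

```python
from dataclasses import dataclass
from typing import Callable


@dataclass(frozen=True)
class Keys:  # hypothetical stand-in for a set of temporary AWS keys
    access_key: str
    expires_at: float  # seconds, on the same clock the caller uses


class ReadOnceCredentials:
    """Keeps the keys from the first read, even after they expire."""

    def __init__(self, fetch: Callable[[], Keys]):
        self._keys = fetch()

    def get(self) -> Keys:
        return self._keys


class RenewingCredentials:
    """Fetches new keys when the cached ones have expired."""

    def __init__(self, fetch: Callable[[], Keys], clock: Callable[[], float]):
        self._fetch, self._clock = fetch, clock
        self._keys = fetch()

    def get(self) -> Keys:
        if self._clock() >= self._keys.expires_at:
            self._keys = self._fetch()
        return self._keys


class FakeSource:
    """Hypothetical key source with a manual clock; keys last one hour."""

    def __init__(self):
        self.now, self.issued = 0.0, 0

    def fetch(self) -> Keys:
        self.issued += 1
        return Keys(f"key-{self.issued}", self.now + 3600)


source = FakeSource()
once = ReadOnceCredentials(source.fetch)                          # reads key-1
renewing = RenewingCredentials(source.fetch, lambda: source.now)  # reads key-2

source.now = 4000.0  # both initial keys have now expired
stale = once.get()      # still key-1, past its expiry
fresh = renewing.get()  # key-3, fetched on demand
```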


### Performance Improvements

* **bedrock:** allocate less memory for large image and PDF requests

  Request bodies no longer escape `+`, `<`, `>`, `&`, `'`, backticks or most non-ASCII text as `\uXXXX`. The JSON is semantically equivalent, but a custom `IAnthropicBedrockCredentials` now sees non-ASCII UTF-8 bytes. If it hashes the body as ASCII text, requests containing non-ASCII characters get an invalid signature.
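
A minimal sketch of why ASCII hashing breaks, written in Python rather than against the SDK. It covers only the non-ASCII case, and assumes the signer hashes the body with SHA-256 and that its ASCII encoder replaces unsupported characters with `?`. The payload is hypothetical.

```python
import hashlib
import json


def sha256_hex(data: bytes) -> str:
    return hashlib.sha256(data).hexdigest()


payload = {"text": "caf\u00e9"}  # hypothetical body with one non-ASCII character

escaped = json.dumps(payload)                        # keeps the \u00e9 escape
unescaped = json.dumps(payload, ensure_ascii=False)  # keeps the raw character

# Both forms decode to the same value.
same_meaning = json.loads(escaped) == json.loads(unescaped)

# The escaped body is pure ASCII, so ASCII and UTF-8 produce identical bytes.
escaped_ok = sha256_hex(escaped.encode("ascii")) == sha256_hex(escaped.encode("utf-8"))

# Assumption: a lossy ASCII encoder turns the raw character into "?".
sent_hash = sha256_hex(unescaped.encode("utf-8"))
ascii_hash = sha256_hex(unescaped.encode("ascii", errors="replace"))
unescaped_ok = sent_hash == ascii_hash  # False: the hash no longer matches the sent bytes
```

Hashing the exact UTF-8 bytes that are sent avoids the mismatch.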

## [1.1.1](https://github.com/anthropics/anthropic-sdk-csharp/compare/Bedrock-v1.1.0...Bedrock-v1.1.1) (2026-12-07)

### Bug Fixes

* **deps:** require System.Text.Json 10.0.13

  An app that pins System.Text.Json below 10.0.13 gets build error NU1605 until it raises the pin.

## [1.1.0](https://github.com/anthropics/anthropic-sdk-csharp/compare/Bedrock-v1.0.7...Bedrock-v1.1.0) (2026-12-01)

### Features

* **api:** add support for Claude Managed Agents on Amazon Bedrock

## [1.0.7](https://github.com/anthropics/anthropic-sdk-csharp/compare/Bedrock-v1.0.6...Bedrock-v1.0.7) (2026-11-30)

### Bug Fixes

* **bedrock:** refuse the Admin API with a clear error

## [1.0.6](https://github.com/anthropics/anthropic-sdk-csharp/compare/Bedrock-v1.0.5...Bedrock-v1.0.6) (2026-11-20)

### Bug Fixes

* **bedrock:** send the user profile ID in the request body

  Amazon Bedrock reads `user_profile_id` from the request body and ignores the `anthropic-user-profile-id` header, so a profile ID given to `AnthropicBedrockClient` was not applied. `AnthropicBedrockClient` now moves it into the body of Messages requests and no longer sends the header. A `user_profile_id` already in the body takes priority over the header.

  Some models on Bedrock do not support user profiles. A request to one of them with a profile ID now fails with a 400 error; before, the ID was ignored. Leave the ID off requests to those models.
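
The precedence rule can be sketched like this. The header and field names come from the release note; the `move_profile_id` helper, the sample IDs and the case-insensitive header match are assumptions for illustration, not the SDK's implementation.

```python
HEADER = "anthropic-user-profile-id"
FIELD = "user_profile_id"


def move_profile_id(headers: dict, body: dict) -> tuple:
    """Hypothetical helper: drop the header and copy its value into the body."""
    new_headers, new_body = {}, dict(body)
    for name, value in headers.items():
        if name.lower() == HEADER:  # assumption: names match case-insensitively
            # setdefault leaves an ID that is already in the body untouched.
            new_body.setdefault(FIELD, value)
        else:
            new_headers[name] = value
    return new_headers, new_body


# The header value moves into the body.
headers_a, body_a = move_profile_id({HEADER: "from-header"}, {"messages": []})

# An ID already in the body wins; the header is still removed.
headers_b, body_b = move_profile_id({HEADER: "from-header"}, {FIELD: "from-body"})
```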

## [1.0.5](https://github.com/anthropics/anthropic-sdk-csharp/compare/Bedrock-v1.0.4...Bedrock-v1.0.5) (2026-11-19)

### Bug Fixes

* **bedrock:** in `AnthropicBedrockMantleClient`, send `User-Agent` with spaces and sign headers that have several values

## [1.0.4](https://github.com/anthropics/anthropic-sdk-csharp/compare/Bedrock-v1.0.3...Bedrock-v1.0.4) (2026-11-17)

### Bug Fixes

* **bedrock:** sign repeated header values

  The signature no longer covers `User-Agent`. The header is sent as before.
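
A rough Python sketch of how repeated values can fit into SigV4 canonical headers, assuming the usual rules: lowercase names in sorted order, trimmed values with inner whitespace collapsed, and repeated values joined with commas. The `canonical_headers` helper and the sample headers are hypothetical, not the SDK's code.

```python
from collections import defaultdict

UNSIGNED = {"user-agent"}  # sent with the request, but left out of the signature


def canonical_headers(headers: list) -> tuple:
    """Hypothetical helper: return (canonical block, signed header names)."""
    grouped = defaultdict(list)
    for name, value in headers:
        key = name.lower()
        if key not in UNSIGNED:
            # Trim the value and collapse runs of whitespace to one space.
            grouped[key].append(" ".join(value.split()))
    names = sorted(grouped)
    block = "".join(f"{n}:{','.join(grouped[n])}\n" for n in names)
    return block, ";".join(names)


block, signed = canonical_headers([
    ("Host", "example.com"),
    ("X-Example", "a"),
    ("x-example", " b  c "),  # repeated header: both values are signed
    ("User-Agent", "demo/1.0"),
])
```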


### Chores

* **internal:** base the Mantle beta wrappers on the generated decorator

## [1.0.3](https://github.com/anthropics/anthropic-sdk-csharp/compare/Bedrock-v1.0.2...Bedrock-v1.0.3) (2026-11-16)

### Bug Fixes

* **bedrock:** format SigV4 dates with the invariant culture
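
SigV4 timestamps use a fixed `YYYYMMDDTHHMMSSZ` layout in UTC, so culture-specific formatting (a non-Gregorian calendar, for example) can produce a value AWS rejects. A minimal Python sketch of culture-independent formatting, with a hypothetical `amz_date` helper that is not part of the SDK:

```python
from datetime import datetime, timedelta, timezone


def amz_date(moment: datetime) -> str:
    """Hypothetical helper: format an aware datetime as a SigV4 timestamp."""
    utc = moment.astimezone(timezone.utc)
    # Plain zero-padded integers do not depend on the process locale.
    return (f"{utc.year:04d}{utc.month:02d}{utc.day:02d}"
            f"T{utc.hour:02d}{utc.minute:02d}{utc.second:02d}Z")


local = datetime(2026, 11, 16, 9, 5, 7, tzinfo=timezone(timedelta(hours=7)))
stamp = amz_date(local)  # "20261116T020507Z"
```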

## [1.0.2](https://github.com/anthropics/anthropic-sdk-csharp/compare/Bedrock-v1.0.1...Bedrock-v1.0.2) (2026-11-10)

### Bug Fixes

* **bedrock:** throw when the model is empty, `"."` or `".."`, and send the `/` in an inference profile's ARN as `%2F`, so the model value can't change the request path
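
The idea is to keep the model inside a single path segment. A minimal Python sketch, where the `invoke_path` helper, the `/model/{id}/invoke` path shape, the sample ARN and the choice to leave `:` unescaped are all assumptions rather than the SDK's implementation:

```python
from urllib.parse import quote


def invoke_path(model: str) -> str:
    """Hypothetical helper: build a request path with the model as one segment."""
    # An empty segment or a dot segment would change which path is requested.
    if model in ("", ".", ".."):
        raise ValueError(f"invalid model: {model!r}")
    # "/" is percent-encoded as %2F; leaving ":" as-is is an assumption.
    return f"/model/{quote(model, safe=':')}/invoke"


arn = "arn:aws:bedrock:us-east-1:123456789012:inference-profile/example"  # sample value
path = invoke_path(arn)
```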

## [1.0.1](https://github.com/anthropics/anthropic-sdk-csharp/compare/Bedrock-v1.0.0...Bedrock-v1.0.1) (2026-10-21)

### Bug Fixes

* **bedrock:** use the region name from the AWS config in `FromEnv()`

## [1.0.0](https://github.com/anthropics/anthropic-sdk-csharp/compare/Bedrock-v0.14.1...Bedrock-v1.0.0) (2026-10-21)

### ⚠ BREAKING CHANGES

* **api:** add support for new API version 2026-10-21

### Features

* **api:** add support for new API version 2026-10-21

## [0.14.1](https://github.com/anthropics/anthropic-sdk-csharp/compare/Bedrock-v0.14.0...Bedrock-v0.14.1) (2026-10-19)

### Bug Fixes

* **bedrock:** sign requests with temporary AWS credentials in `FromEnv()`

## [0.14.0](https://github.com/anthropics/anthropic-sdk-csharp/compare/Bedrock-v0.13.7...Bedrock-v0.14.0) (2026-10-14)

### Features

* **client:** add native support for OpenTelemetry tracing

  To collect the SDK's spans, add the `com.anthropic.sdk.csharp*` source to your tracer provider. To disable tracing, initialize the client with `OpenTelemetry = false` or set `ANTHROPIC_OPEN_TELEMETRY=false`. Learn more in the [documentation](https://platform.claude.com/docs/en/manage-claude/opentelemetry/sdk).

## 0.13.7 (2026-10-07)

Full Changelog: [Bedrock-v0.13.6...Bedrock-v0.13.7](https://github.com/anthropics/anthropic-sdk-csharp/compare/Bedrock-v0.13.6...Bedrock-v0.13.7)

## 0.13.6 (2026-09-30)

Full Changelog: [Bedrock-v0.13.5...Bedrock-v0.13.6](https://github.com/anthropics/anthropic-sdk-csharp/compare/Bedrock-v0.13.5...Bedrock-v0.13.6)

## 0.13.5 (2026-09-30)

Full Changelog: [Bedrock-v0.13.4...Bedrock-v0.13.5](https://github.com/anthropics/anthropic-sdk-csharp/compare/Bedrock-v0.13.4...Bedrock-v0.13.5)

## 0.13.4 (2026-09-28)

Full Changelog: [Bedrock-v0.13.3...Bedrock-v0.13.4](https://github.com/anthropics/anthropic-sdk-csharp/compare/Bedrock-v0.13.3...Bedrock-v0.13.4)

## 0.13.3 (2026-09-22)

Full Changelog: [Bedrock-v0.13.2...Bedrock-v0.13.3](https://github.com/anthropics/anthropic-sdk-csharp/compare/Bedrock-v0.13.2...Bedrock-v0.13.3)

## 0.13.2 (2026-09-18)

Full Changelog: [Bedrock-v0.13.1...Bedrock-v0.13.2](https://github.com/anthropics/anthropic-sdk-csharp/compare/Bedrock-v0.13.1...Bedrock-v0.13.2)

### Bug Fixes

* **bedrock:** surface EventStream exception and error frames as stream errors ([#236](https://github.com/anthropics/anthropic-sdk-csharp/issues/236)) ([9b299f3](https://github.com/anthropics/anthropic-sdk-csharp/commit/9b299f3bb249e23d24f30ca30334a22cc3de5a08))
* **client:** join multiple anthropic-beta values with a comma and no space ([#237](https://github.com/anthropics/anthropic-sdk-csharp/issues/237)) ([5e47840](https://github.com/anthropics/anthropic-sdk-csharp/commit/5e47840dbc37598481cf86fd0720969ea4887690))

## 0.13.1 (2026-08-27)

Full Changelog: [Bedrock-v0.13.0...Bedrock-v0.13.1](https://github.com/anthropics/anthropic-sdk-csharp/compare/Bedrock-v0.13.0...Bedrock-v0.13.1)

### Bug Fixes

* **aws,bedrock:** sign every value of repeated query keys ([#197](https://github.com/anthropics/anthropic-sdk-csharp/issues/197)) ([f7aee66](https://github.com/anthropics/anthropic-sdk-csharp/commit/f7aee665abf6e810afa2167bd1e9650b3ffeca6d))
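
A short Python sketch of a canonical query string that keeps repeated keys, assuming pairs are percent-encoded and then sorted by key and by value. The `canonical_query` helper and the sample parameters are hypothetical, not the SDK's code.

```python
from urllib.parse import quote


def canonical_query(params: list) -> str:
    """Hypothetical helper: encode and sort every (key, value) pair."""
    # A list of pairs keeps repeated keys, whereas a dict keeps only the last value.
    encoded = sorted((quote(k, safe=""), quote(v, safe="")) for k, v in params)
    return "&".join(f"{k}={v}" for k, v in encoded)


params = [("b", "2"), ("a", "x y"), ("b", "1")]
complete = canonical_query(params)                  # "a=x%20y&b=1&b=2"
lossy = canonical_query(list(dict(params).items()))  # "a=x%20y&b=1"
```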

## 0.13.0 (2026-08-26)

Full Changelog: [Bedrock-v0.12.0...Bedrock-v0.13.0](https://github.com/anthropics/anthropic-sdk-csharp/compare/Bedrock-v0.12.0...Bedrock-v0.13.0)

### Features

* **api:** add support for Organization API endpoints ([b255cba](https://github.com/anthropics/anthropic-sdk-csharp/commit/b255cba4fc11cae270c38b15902c8c065be407b1))

## 0.12.0 (2026-08-19)

Full Changelog: [Bedrock-v0.11.1...Bedrock-v0.12.0](https://github.com/anthropics/anthropic-sdk-csharp/compare/Bedrock-v0.11.1...Bedrock-v0.12.0)

### Features

* **api:** Files and Skills APIs are now GA; add computer use and browser use toolsets ([42206f3](https://github.com/anthropics/anthropic-sdk-csharp/commit/42206f355db7a557253a63307b102b2024561e23))


### Bug Fixes

* suppress env-resolved first-party credentials in Vertex, Aws, and Mantle clients ([#153](https://github.com/anthropics/anthropic-sdk-csharp/issues/153)) ([e955dfe](https://github.com/anthropics/anthropic-sdk-csharp/commit/e955dfef3cc11cdc03991c6b32ff497b24766550))

## 0.11.1 (2026-08-07)

Full Changelog: [Bedrock-v0.11.0...Bedrock-v0.11.1](https://github.com/anthropics/anthropic-sdk-csharp/compare/Bedrock-v0.11.0...Bedrock-v0.11.1)

### Bug Fixes

* **client:** preserve the URL port when adapting Bedrock and Vertex requests ([#137](https://github.com/anthropics/anthropic-sdk-csharp/issues/137)) ([6ef8819](https://github.com/anthropics/anthropic-sdk-csharp/commit/6ef881945d122f20c551c8875d49eefb40dc58f6))

## 0.11.0 (2026-07-16)

Full Changelog: [Bedrock-v0.10.2...Bedrock-v0.11.0](https://github.com/anthropics/anthropic-sdk-csharp/compare/Bedrock-v0.10.2...Bedrock-v0.11.0)

### Features

* **api:** add support for dreaming ([1228406](https://github.com/anthropics/anthropic-sdk-csharp/commit/1228406b6983f844738e88965e6d837347b62532))
* **api:** add support for MCP Tunnels ([adea206](https://github.com/anthropics/anthropic-sdk-csharp/commit/adea2067ddf9253ba37ed21b79cb34e1082cae31))

## 0.10.2 (2026-06-24)

Full Changelog: [Bedrock-v0.10.1...Bedrock-v0.10.2](https://github.com/anthropics/anthropic-sdk-csharp/compare/Bedrock-v0.10.1...Bedrock-v0.10.2)

### Chores

* **internal:** add lock file ([#63](https://github.com/anthropics/anthropic-sdk-csharp/issues/63)) ([6a75efb](https://github.com/anthropics/anthropic-sdk-csharp/commit/6a75efbe17fc5741cd809bcb6d4ce4514eb0fd37))

## 0.10.1 (2026-06-15)

Full Changelog: [Bedrock-v0.10.0...Bedrock-v0.10.1](https://github.com/anthropics/anthropic-sdk-csharp/compare/Bedrock-v0.10.0...Bedrock-v0.10.1)

### Bug Fixes

* **bedrock:** never send first-party env credentials to AWS ([#43](https://github.com/anthropics/anthropic-sdk-csharp/issues/43)) ([a22084e](https://github.com/anthropics/anthropic-sdk-csharp/commit/a22084e557ee826c887ab5241b742a79caecdc9a))

## 0.10.0 (2026-06-09)

Full Changelog: [Bedrock-v0.9.0...Bedrock-v0.10.0](https://github.com/anthropics/anthropic-sdk-csharp/compare/Bedrock-v0.9.0...Bedrock-v0.10.0)

### Features

* **api:** add support for Managed Agents deployments and environment variable credentials ([01bc60a](https://github.com/anthropics/anthropic-sdk-csharp/commit/01bc60a83bf0bf95ae00d88ca48f9587644733a1))

## 0.9.0 (2026-06-09)

Full Changelog: [Bedrock-v0.8.1...Bedrock-v0.9.0](https://github.com/anthropics/anthropic-sdk-csharp/compare/Bedrock-v0.8.1...Bedrock-v0.9.0)

### Features

* **api:** add support for claude-mythos-5 and claude-fable-5, with support for server-side fallbacks on refusal ([a9d68ed](https://github.com/anthropics/anthropic-sdk-csharp/commit/a9d68ed7e6b023429943e8f9662a7d45bc407890))
* **client:** add client-side fallbacks middleware for API providers that do not support server-side fallbacks ([a9d68ed](https://github.com/anthropics/anthropic-sdk-csharp/commit/a9d68ed7e6b023429943e8f9662a7d45bc407890))

## 0.8.1 (2026-05-11)

Full Changelog: [Bedrock-v0.8.0...Bedrock-v0.8.1](https://github.com/anthropics/anthropic-sdk-csharp/compare/Bedrock-v0.8.0...Bedrock-v0.8.1)

### Bug Fixes

* **aws,bedrock:** preserve multipart Content-Type and collapse multi-value headers in SigV4 signing; add SSO package deps ([#837](https://github.com/anthropics/anthropic-sdk-csharp/issues/837)) ([9aa2083](https://github.com/anthropics/anthropic-sdk-csharp/commit/9aa20832da1ad509afeeeb9d55bca84959672ef4))

## 0.8.0 (2026-05-06)

Full Changelog: [Bedrock-v0.7.0...Bedrock-v0.8.0](https://github.com/anthropics/anthropic-sdk-csharp/compare/Bedrock-v0.7.0...Bedrock-v0.8.0)

### Features

* **api:** add support for Managed Agents multiagents and outcomes, webhooks, and vault validation ([31b3066](https://github.com/anthropics/anthropic-sdk-csharp/commit/31b306669314992e0b4a03a66c4c973662486ee7))

## 0.7.0 (2026-05-05)

Full Changelog: [Bedrock-v0.6.0...Bedrock-v0.7.0](https://github.com/anthropics/anthropic-sdk-csharp/compare/Bedrock-v0.6.0...Bedrock-v0.7.0)

### Features

* **client:** add Workload Identity Federation, interactive OAuth, and auth profiles ([#832](https://github.com/anthropics/anthropic-sdk-csharp/issues/832)) ([cb1a18b](https://github.com/anthropics/anthropic-sdk-csharp/commit/cb1a18bd44f44838dd558ee5e74c40800f977703))


### Bug Fixes

* **client:** adjust credentials auth to be consistent with other SDKs ([#829](https://github.com/anthropics/anthropic-sdk-csharp/issues/829)) ([7dd7106](https://github.com/anthropics/anthropic-sdk-csharp/commit/7dd7106d73553e5768513d9aa3e8b3b523b789ee))

## 0.6.0 (2026-04-23)

Full Changelog: [Bedrock-v0.5.0...Bedrock-v0.6.0](https://github.com/anthropics/anthropic-sdk-csharp/compare/Bedrock-v0.5.0...Bedrock-v0.6.0)

### Features

* **api:** CMA Memory public beta ([011860b](https://github.com/anthropics/anthropic-sdk-csharp/commit/011860bdbce23dd5c04421bd33eae30aefc2bf34))


### Chores

* add missing interface method ([9e9a5b3](https://github.com/anthropics/anthropic-sdk-csharp/commit/9e9a5b37a5bbefa6ad53d6349e447e272b6ec091))

## 0.5.0 (2026-04-16)

Full Changelog: [Bedrock-v0.4.0...Bedrock-v0.5.0](https://github.com/anthropics/anthropic-sdk-csharp/compare/Bedrock-v0.4.0...Bedrock-v0.5.0)

### Features

* **api:** add claude-opus-4-7, token budgets and user_profiles ([93c87dd](https://github.com/anthropics/anthropic-sdk-csharp/commit/93c87dd4d3a9179f7b5f3280fdb8ab27297607bb))

## 0.4.0 (2026-04-14)

Full Changelog: [Bedrock-v0.3.0...Bedrock-v0.4.0](https://github.com/anthropics/anthropic-sdk-csharp/compare/Bedrock-v0.3.0...Bedrock-v0.4.0)

### Features

* **bedrock:** use auth header for Mantle client ([#793](https://github.com/anthropics/anthropic-sdk-csharp/issues/793)) ([2a2e2c3](https://github.com/anthropics/anthropic-sdk-csharp/commit/2a2e2c3cc4740381f52a364acefeb25656abcfcd))

## 0.3.0 (2026-04-08)

Full Changelog: [Bedrock-v0.2.0...Bedrock-v0.3.0](https://github.com/anthropics/anthropic-sdk-csharp/compare/Bedrock-v0.2.0...Bedrock-v0.3.0)

### Features

* **api:** add support for Claude Managed Agents ([aa4b900](https://github.com/anthropics/anthropic-sdk-csharp/commit/aa4b900c386fa073fc82db4f29bcb9473c8b6282))

## 0.2.0 (2026-04-07)

Full Changelog: [Bedrock-v0.1.2...Bedrock-v0.2.0](https://github.com/anthropics/anthropic-sdk-csharp/compare/Bedrock-v0.1.2...Bedrock-v0.2.0)

### Features

* **bedrock:** create Bedrock Mantle client ([#768](https://github.com/anthropics/anthropic-sdk-csharp/issues/768)) ([7141e34](https://github.com/anthropics/anthropic-sdk-csharp/commit/7141e3487d09f8e02567359d438e48061554b858))

## 0.1.2 (2026-04-01)

Full Changelog: [Bedrock-v0.1.1...Bedrock-v0.1.2](https://github.com/anthropics/anthropic-sdk-csharp/compare/Bedrock-v0.1.1...Bedrock-v0.1.2)

### Bug Fixes

* **client:** update Bearer scheme casing to match AWS requirement ([#152](https://github.com/anthropics/anthropic-sdk-csharp/issues/152)) ([aa71d57](https://github.com/anthropics/anthropic-sdk-csharp/commit/aa71d5766f1053501f88e97519205cd41e9e2371))

## 0.1.1 (2026-03-31)

Full Changelog: [Bedrock-v0.1.0...Bedrock-v0.1.1](https://github.com/anthropics/anthropic-sdk-csharp/compare/Bedrock-v0.1.0...Bedrock-v0.1.1)

### Bug Fixes

* handle oversized SSE events in Bedrock SseEventContentWrapper ([#147](https://github.com/anthropics/anthropic-sdk-csharp/issues/147)) ([dcbf8cc](https://github.com/anthropics/anthropic-sdk-csharp/commit/dcbf8ccb4dc4f1d67fe85e3ff1248517bea6af23))

## 0.1.0 (2026-03-16)

Full Changelog: [Bedrock-v0.0.1...Bedrock-v0.1.0](https://github.com/anthropics/anthropic-sdk-csharp/compare/Bedrock-v0.0.1...Bedrock-v0.1.0)

### Features

* **tests:** update mock server ([775f7d1](https://github.com/anthropics/anthropic-sdk-csharp/commit/775f7d174fe5729675c7fe91d1c7bd9749e7c053))


### Bug Fixes

* **docs:** make XML comments valid ([#141](https://github.com/anthropics/anthropic-sdk-csharp/issues/141)) ([6251881](https://github.com/anthropics/anthropic-sdk-csharp/commit/62518812ab63e2ef7162e803167e821815160661))


### Chores

* **client:** update Microsoft.Bcl.Memory ([5fcec90](https://github.com/anthropics/anthropic-sdk-csharp/commit/5fcec90dffb11bb3f99ff5ecd919d193c8994abb))
* **docs:** add undocumented parameters to README ([1d996bb](https://github.com/anthropics/anthropic-sdk-csharp/commit/1d996bb26dc18826832dc56ed44fb82669f1ee68))
* **docs:** minor example cleanup ([e14da75](https://github.com/anthropics/anthropic-sdk-csharp/commit/e14da75bf138420ed889c2fbc0b6f80956345e4d))

## 0.0.1 (2026-02-12)

Full Changelog: [...Bedrock-v0.0.1](https://github.com/anthropics/anthropic-sdk-csharp/compare/...Bedrock-v0.0.1)

### Features

* add Vertex provider ([#108](https://github.com/anthropics/anthropic-sdk-csharp/issues/108)) ([154b77b](https://github.com/anthropics/anthropic-sdk-csharp/commit/154b77beb7957e731e1ff0620bf913d632897c47))
